# Feature Development Plugin

A structured workflow for feature development, with specialized agents for codebase exploration, architecture design, and quality review.

## Overview

The Feature Development Plugin provides a systematic 7-phase approach to building new features. Instead of jumping straight into code, it guides you through understanding the codebase, answering clarifying questions, designing the architecture, and reviewing for quality. The goal is a better-designed feature that follows the patterns already in your code.

## Philosophy

Building features requires more than just writing code. You need to:
- **Understand the codebase** before making changes
- **Ask questions** to clarify ambiguous requirements
- **Design thoughtfully** before implementing
- **Review for quality** after building

This plugin builds these practices into a structured workflow that starts when you run the `/feature-dev` command.

## Command: `/feature-dev`

Launches a guided feature development workflow with 7 distinct phases.

**Usage:**
```bash
/feature-dev Add user authentication with OAuth
```

Or run it without a feature description:
```bash
/feature-dev
```

Enter the command in a Claude Code session, not at your shell prompt. It guides you through each phase interactively.

## The 7-Phase Workflow

### Phase 1: Discovery

**Goal**: Understand what needs to be built

**What happens:**
- Clarifies the feature request if it's unclear
- Asks what problem you're solving
- Identifies constraints and requirements
- Summarizes understanding and confirms with you

**Example:**
```
You: /feature-dev Add caching
Claude: Let me understand what you need...
        - What should be cached? (API responses, computed values, etc.)
        - What are your performance requirements?
        - Do you have a preferred caching solution?
```

### Phase 2: Codebase Exploration

**Goal**: Understand relevant existing code and patterns

**What happens:**
- Launches 2-3 `code-explorer` agents in parallel
- Assigns each agent a different aspect (similar features, architecture, UI patterns)
- Collects each agent's analysis and its list of key files to read
- Reads all identified files to build a detailed understanding
- Presents a summary of the findings

**Agents launched:**
- "Find features similar to [feature] and trace implementation"
- "Map the architecture and abstractions for [area]"
- "Analyze current implementation of [related feature]"
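
The fan-out in this phase can be pictured as a parallel map followed by a merge. This is a minimal sketch of that pattern, not the plugin's implementation: `ExplorerResult`, `RunAgent`, `buildTasks`, `mergeKeyFiles`, `explore`, and the stub agent are all hypothetical names, and it assumes each agent returns a plain list of file paths.

```typescript
// Assumption: a hypothetical structured result for one code-explorer run.
interface ExplorerResult {
  task: string;
  keyFiles: string[];
}

// Assumption: a hypothetical function that runs one agent on one task.
type RunAgent = (task: string) => Promise<ExplorerResult>;

// Fill in the three task templates.
function buildTasks(feature: string, area: string, related: string): string[] {
  return [
    `Find features similar to ${feature} and trace implementation`,
    `Map the architecture and abstractions for ${area}`,
    `Analyze current implementation of ${related}`,
  ];
}

// Combine every agent's key files, dropping duplicates but keeping first-seen order.
function mergeKeyFiles(results: ExplorerResult[]): string[] {
  return Array.from(new Set(results.flatMap((result) => result.keyFiles)));
}

// Start all agents at once, wait for all of them, then build one reading list.
async function explore(tasks: string[], runAgent: RunAgent): Promise<string[]> {
  const results = await Promise.all(tasks.map((task) => runAgent(task)));
  return mergeKeyFiles(results);
}

// Stub agent with canned answers, for illustration only.
const stubAgent: RunAgent = async (task) => ({
  task,
  keyFiles: task.startsWith("Map")
    ? ["src/auth/AuthService.ts", "src/config/security.ts"]
    : ["src/auth/AuthService.ts"],
});

explore(buildTasks("OAuth login", "authentication", "session management"), stubAgent)
  .then((files) => console.log(files));
```

If several agents point at the same core file, merging before reading avoids going through it more than once.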

**Example output:**
```
Found similar features:
- User authentication (src/auth/): Uses JWT tokens, middleware pattern
- Session management (src/session/): Redis-backed, 24hr expiry
- API security (src/api/middleware/): Rate limiting, CORS

Key files to understand:
- src/auth/AuthService.ts:45 - Core authentication logic
- src/middleware/authMiddleware.ts:12 - Request authentication
- src/config/security.ts:8 - Security configuration
```
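
If you want to turn the key-file list into a checklist of your own, a small parser is enough. This sketch assumes entries follow the `- path:line - description` shape of the example output, which is illustrative rather than a guaranteed format; `KeyFile` and `parseKeyFiles` are hypothetical names.

```typescript
// Hypothetical record for one "path:line - description" entry.
interface KeyFile {
  path: string;
  line: number;
  note: string;
}

// Assumption: entries look like "- src/file.ts:45 - Description" and paths contain no spaces.
const KEY_FILE_PATTERN = /^- (\S+):(\d+) - (.+)$/;

// Return only the lines that carry a file:line reference; ignore everything else.
function parseKeyFiles(output: string): KeyFile[] {
  const files: KeyFile[] = [];
  for (const text of output.split("\n")) {
    const match = KEY_FILE_PATTERN.exec(text.trim());
    if (match) {
      files.push({ path: match[1], line: Number(match[2]), note: match[3] });
    }
  }
  return files;
}

const sampleOutput = [
  "- User authentication (src/auth/): Uses JWT tokens, middleware pattern",
  "- src/auth/AuthService.ts:45 - Core authentication logic",
  "- src/config/security.ts:8 - Security configuration",
].join("\n");

// The first line has no line number, so only the last two entries are returned.
console.log(parseKeyFiles(sampleOutput));
```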

### Phase 3: Clarifying Questions

**Goal**: Fill in gaps and resolve all ambiguities

**What happens:**
- Reviews codebase findings and feature request
- Identifies underspecified aspects:
  - Edge cases
  - Error handling
  - Integration points
  - Backward compatibility
  - Performance needs
- Presents all questions in an organized list
- **Waits for your answers before proceeding**

**Example:**
```
Before designing the architecture, I need to clarify:

1. OAuth provider: Which OAuth providers? (Google, GitHub, custom?)
2. User data: Store OAuth tokens or just user profile?
3. Existing auth: Replace current auth or add alongside?
4. Sessions: Integrate with existing session management?
5. Error handling: How to handle OAuth failures?
```

**Critical**: Design does not begin until you answer, so open questions are resolved here rather than guessed at later.
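
The wait in this phase acts like a simple gate. A minimal sketch, assuming questions are tracked as records with an optional answer; `Question`, `unanswered`, and `canStartDesign` are hypothetical names, not part of the plugin.

```typescript
// Hypothetical record for one clarifying question.
interface Question {
  topic: string;
  answer?: string;
}

// A question stays open until it has a non-blank answer.
function unanswered(questions: Question[]): Question[] {
  return questions.filter((q) => (q.answer ?? "").trim() === "");
}

// Design may start only when no question is left open.
function canStartDesign(questions: Question[]): boolean {
  return unanswered(questions).length === 0;
}

const questions: Question[] = [
  { topic: "OAuth provider", answer: "Google and GitHub" },
  { topic: "Existing auth", answer: "Add alongside" },
  { topic: "Sessions" },
];

console.log(canStartDesign(questions)); // false: "Sessions" has no answer yet
```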

### Phase 4: Architecture Design

**Goal**: Design multiple implementation approaches

**What happens:**
- Launches 2-3 `code-architect` agents with different focuses:
  - **Minimal changes**: Smallest change, maximum reuse
  - **Clean architecture**: Maintainability, elegant abstractions
  - **Pragmatic balance**: A trade-off between speed and quality
- Reviews all approaches
- Decides which approach best fits the task
- Presents a comparison with trade-offs and a recommendation
- **Asks which approach you prefer**

**Example output:**
```
I've designed 3 approaches:

Approach 1: Minimal Changes
- Extend existing AuthService with OAuth methods
- Add new OAuth routes to existing auth router
- Minimal refactoring required
Pros: Fast, low risk
Cons: Couples OAuth to existing auth, harder to test

Approach 2: Clean Architecture
- New OAuthService with dedicated interface
- Separate OAuth router and middleware
- Refactor AuthService to use common interface
Pros: Clean separation, testable, maintainable
Cons: More files, more refactoring

Approach 3: Pragmatic Balance
- New OAuthProvider abstraction
- Integrate into existing AuthService
- Minimal refactoring, good boundaries
Pros: Balanced complexity and cleanliness
Cons: Some coupling remains

Recommendation: Approach 3 - gives you clean boundaries without
excessive refactoring, and fits your existing architecture well.

Which approach would you like to use?
```
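
To make Approach 3 concrete, here is one way the `OAuthProvider` abstraction could plug into `AuthService`. Only those two names come from the example; the method names, the `UserProfile` shape, the fake provider, and its URL are assumptions, and the design you get will depend on your codebase.

```typescript
// Assumption: a hypothetical minimal profile returned after login.
interface UserProfile {
  id: string;
  email: string;
}

// The boundary: everything provider-specific lives behind this interface.
// Method names are hypothetical.
interface OAuthProvider {
  readonly name: string;
  authorizationUrl(state: string): string;
  exchangeCode(code: string): Promise<UserProfile>;
}

// The existing service gains OAuth entry points but no provider-specific logic.
class AuthService {
  private readonly providers = new Map<string, OAuthProvider>();

  registerProvider(provider: OAuthProvider): void {
    this.providers.set(provider.name, provider);
  }

  // Return the URL to redirect the user to.
  startOAuth(name: string, state: string): string {
    return this.lookup(name).authorizationUrl(state);
  }

  // Trade the authorization code for the user's profile.
  completeOAuth(name: string, code: string): Promise<UserProfile> {
    return this.lookup(name).exchangeCode(code);
  }

  private lookup(name: string): OAuthProvider {
    const provider = this.providers.get(name);
    if (!provider) throw new Error(`Unknown OAuth provider: ${name}`);
    return provider;
  }
}

// Fake provider with a placeholder URL; a real one also sends client_id and response_type.
const fakeProvider: OAuthProvider = {
  name: "fake",
  authorizationUrl: (state) =>
    `https://auth.example.com/authorize?state=${encodeURIComponent(state)}`,
  exchangeCode: async (code) => ({ id: `user-${code}`, email: "dev@example.com" }),
};

const auth = new AuthService();
auth.registerProvider(fakeProvider);
console.log(auth.startOAuth("fake", "abc")); // https://auth.example.com/authorize?state=abc
```

Providers can be faked in tests, but `AuthService` still owns the OAuth flow. That is the remaining coupling listed under the approach's cons.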

### Phase 5: Implementation

**Goal**: Build the feature

**What happens:**
- **Waits for explicit approval** before starting
- Reads all relevant files identified in previous phases
- Implements the chosen architecture
- Follows codebase conventions strictly
- Writes clean, well-documented code
- Updates the todo list as work progresses

**Notes:**
- Starts only after you approve
- Follows the patterns discovered in Phase 2
- Uses the architecture you chose in Phase 4
- Tracks progress throughout

### Phase 6: Quality Review

**Goal**: Ensure code is simple, DRY, elegant, and functionally correct

**What happens:**
- Launches 3 `code-reviewer` agents in parallel with different focuses:
  - **Simplicity/DRY/Elegance**: Code quality and maintainability
  - **Bugs/Correctness**: Functional correctness and logic errors
  - **Conventions/Abstractions**: Project standards and patterns
- Consolidates findings
- Identifies the highest-severity issues
- **Presents findings and asks what you want to do**:
  - Fix now
  - Fix later
  - Proceed as-is
- Addresses issues based on your decision
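
The consolidation step can be sketched as a merge followed by a sort. This is an illustration rather than the plugin's logic: `Finding` and `consolidate` are hypothetical names, and it assumes two findings at the same `file:line` describe the same issue.

```typescript
type Severity = "high" | "medium";

// Hypothetical shape of one reviewer finding.
interface Finding {
  location: string; // file:line reference
  message: string;
  severity: Severity;
}

// Lower rank means more severe.
const RANK: Record<Severity, number> = { high: 0, medium: 1 };

function consolidate(reviews: Finding[][]): Finding[] {
  const byLocation = new Map<string, Finding>();
  for (const finding of reviews.flat()) {
    const seen = byLocation.get(finding.location);
    // Assumption: same location means same issue, so keep the more severe report.
    if (!seen || RANK[finding.severity] < RANK[seen.severity]) {
      byLocation.set(finding.location, finding);
    }
  }
  // List the most severe findings first.
  return Array.from(byLocation.values()).sort(
    (a, b) => RANK[a.severity] - RANK[b.severity],
  );
}

const consolidated = consolidate([
  [{ location: "src/auth/oauth.ts:120", message: "Simplify token refresh", severity: "medium" }],
  [{ location: "src/auth/oauth.ts:67", message: "Missing error handling", severity: "high" }],
  [{ location: "src/auth/oauth.ts:67", message: "Unhandled failure path", severity: "medium" }],
]);

console.log(consolidated.map((finding) => finding.location));
```

Keying on location alone can hide two unrelated issues on one line, so a stricter version might also compare the messages.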

**Example output:**
```
Code Review Results:

High Priority Issues:
1. Missing error handling in OAuth callback (src/auth/oauth.ts:67)
2. Memory leak: OAuth state not cleaned up (src/auth/oauth.ts:89)

Medium Priority:
1. Could simplify token refresh logic (src/auth/oauth.ts:120)
2. Consider extracting OAuth config validation

All tests pass. Code follows project conventions.

What would you like to do?
```
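
If you chose "Fix now" for the two high-priority issues in this example, the fix might look roughly like the following. It is a sketch under assumptions: `OAuthStateStore`, `handleCallback`, the in-memory `Map`, and the ten-minute expiry are all hypothetical, since the example does not show the contents of `src/auth/oauth.ts`.

```typescript
// Hypothetical in-memory store for pending OAuth state values.
class OAuthStateStore {
  private readonly expiries = new Map<string, number>();
  private readonly ttlMs: number;
  private readonly now: () => number;

  constructor(ttlMs: number, now: () => number = Date.now) {
    this.ttlMs = ttlMs;
    this.now = now;
  }

  // Drop expired entries on every insert so abandoned logins do not pile up.
  add(state: string): void {
    const current = this.now();
    this.expiries.forEach((expiry, key) => {
      if (expiry <= current) this.expiries.delete(key);
    });
    this.expiries.set(state, current + this.ttlMs);
  }

  // Each state is single-use: it is removed whether or not it was still valid.
  consume(state: string): boolean {
    const expiry = this.expiries.get(state);
    this.expiries.delete(state);
    return expiry !== undefined && this.now() < expiry;
  }

  get size(): number {
    return this.expiries.size;
  }
}

type CallbackResult = { ok: true; code: string } | { ok: false; reason: string };

// Handle each failure path explicitly instead of assuming a code is present.
function handleCallback(
  query: { state?: string; code?: string; error?: string },
  states: OAuthStateStore,
): CallbackResult {
  if (!query.state || !states.consume(query.state)) {
    return { ok: false, reason: "invalid_state" };
  }
  if (query.error) return { ok: false, reason: query.error };
  if (!query.code) return { ok: false, reason: "missing_code" };
  return { ok: true, code: query.code };
}

// Assumption: a ten-minute lifetime. Real state values must be unguessable.
const pendingStates = new OAuthStateStore(10 * 60 * 1000);
pendingStates.add("demo-state");
console.log(handleCallback({ state: "demo-state", code: "abc" }, pendingStates).ok); // true
console.log(handleCallback({ state: "demo-state", code: "abc" }, pendingStates).ok); // false
```

For CSRF protection, the state value also needs to be tied to the user's browser session, which this sketch leaves out.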

### Phase 7: Summary

**Goal**: Document what was accomplished

**What happens:**
- Marks all todos complete
- Summarizes:
  - What was built
  - Key decisions made
  - Files modified
  - Suggested next steps

**Example:**
```
Feature Complete: OAuth Authentication

What was built:
- OAuth provider abstraction supporting Google and GitHub
- OAuth routes and middleware integrated with existing auth
- Token refresh and session integration
- Error handling for all OAuth flows

Key decisions:
- Used pragmatic approach with OAuthProvider abstraction
- Integrated with existing session management
- Added OAuth state to prevent CSRF

Files modified:
- src/auth/OAuthProvider.ts (new)
- src/auth/AuthService.ts
- src/routes/auth.ts
- src/middleware/authMiddleware.ts

Suggested next steps:
- Add tests for OAuth flows
- Add more OAuth providers (Microsoft, Apple)
- Update documentation
```
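
Taken together, the phases run in order and pause wherever they need your input. This sketch models those pauses as prerequisites, based on the phase descriptions; it is not how the plugin is implemented, and `UserInput`, `PHASES`, and `runnablePhases` are hypothetical names.

```typescript
// Hypothetical labels for the points where the workflow waits for you.
type UserInput = "confirmation" | "answers" | "approach" | "approval" | "review-decision";

interface Phase {
  name: string;
  requires: UserInput[]; // inputs needed before this phase can start
}

// Assumption: each pause is modeled as a prerequisite of the phase it unblocks.
const PHASES: Phase[] = [
  { name: "Discovery", requires: [] },
  { name: "Codebase Exploration", requires: ["confirmation"] },
  { name: "Clarifying Questions", requires: [] },
  { name: "Architecture Design", requires: ["answers"] },
  { name: "Implementation", requires: ["approach", "approval"] },
  { name: "Quality Review", requires: [] },
  { name: "Summary", requires: ["review-decision"] },
];

// Walk the phases in order and stop at the first one with a missing input.
function runnablePhases(received: Set<UserInput>): string[] {
  const runnable: string[] = [];
  for (const phase of PHASES) {
    if (!phase.requires.every((input) => received.has(input))) break;
    runnable.push(phase.name);
  }
  return runnable;
}

// Choosing an approach is not enough: without approval, Implementation is not reached.
console.log(runnablePhases(new Set<UserInput>(["confirmation", "answers", "approach"])));
```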

## Agents

### `code-explorer`

**Purpose**: Deeply analyzes existing codebase features by tracing execution paths

**Focus areas:**
- Entry points and call chains
- Data flow and transformations
- Architecture layers and patterns
- Dependencies and integrations
- Implementation details

**When triggered:**
- Automatically in Phase 2
- Can be invoked manually when exploring code

**Output:**
- Entry points with file:line references
- Step-by-step execution flow
- Key components and responsibilities
- Architecture insights
- List of essential files to read

### `code-architect`

**Purpose**: Designs feature architectures and implementation blueprints

**Focus areas:**
- Codebase pattern analysis
- Architecture decisions
- Component design
- Implementation roadmap
- Data flow and build sequence

**When triggered:**
- Automatically in Phase 4
- Can be invoked manually for architecture design

**Output:**
- Patterns and conventions found
- Architecture decision with rationale
- Complete component design
- Implementation map with specific files
- Build sequence with phases

### `code-reviewer`

**Purpose**: Reviews code for bugs, quality issues, and adherence to project conventions

**Focus areas:**
- Project guideline compliance (CLAUDE.md)
- Bug detection
- Code quality issues
- Confidence-based filtering (reports only issues with a confidence score ≥80)

**When triggered:**
- Automatically in Phase 6
- Can be invoked manually after writing code

**Output:**
- Critical issues (confidence 75-100)
- Important issues (confidence 50-74)
- Specific fixes with file:line references
- Project guideline references
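
The ≥80 filter from the focus areas amounts to a threshold check before reporting. A minimal sketch with a 0-100 score; `Issue` and `reportable` are hypothetical names, not the agent's output format.

```typescript
// Hypothetical shape of one reviewed issue.
interface Issue {
  message: string;
  confidence: number; // 0-100
}

const MIN_CONFIDENCE = 80;

// Drop low-confidence issues.
function reportable(issues: Issue[]): Issue[] {
  return issues.filter((issue) => issue.confidence >= MIN_CONFIDENCE);
}

const kept = reportable([
  { message: "Missing error handling", confidence: 95 },
  { message: "Violates a CLAUDE.md guideline", confidence: 80 },
  { message: "Possible race condition", confidence: 60 },
]);

// The 60-confidence issue is dropped; a score of exactly 80 is kept.
console.log(kept.length); // 2
```

A high threshold trades some missed issues for fewer false positives in the report.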

## Usage Patterns

### Full workflow (recommended for new features)

```bash
/feature-dev Add rate limiting to API endpoints
```

Let the workflow guide you through all 7 phases.

### Manual agent invocation

**Explore a feature:**
```
"Launch code-explorer to trace how authentication works"
```

**Design architecture:**
```
"Launch code-architect to design the caching layer"
```

**Review code:**
```
"Launch code-reviewer to check my recent changes"
```

## Best Practices

1. **Use the full workflow for complex features**: The 7 phases put planning ahead of implementation
2. **Answer clarifying questions thoughtfully**: Your Phase 3 answers shape the designs in Phase 4
3. **Choose architecture deliberately**: Phase 4 lays out the trade-offs so you can weigh them
4. **Don't skip code review**: Phase 6 catches issues before they reach production
5. **Read the suggested files**: Phase 2 identifies key files; read them to understand the context

## When to Use This Plugin

**Use for:**
- New features that touch multiple files
- Features requiring architectural decisions
- Complex integrations with existing code
- Features with unclear or incomplete requirements

**Don't use for:**
- Single-line bug fixes
- Trivial changes
- Well-defined, simple tasks
- Urgent hotfixes

## Requirements

- Claude Code installed
- A Git repository (for code review)
- An existing codebase (the workflow learns patterns from the code already there)

## Troubleshooting

### Agents take too long

**Issue**: Code exploration or architecture agents are slow

**Solution**:
- Expect longer runs on large codebases; this is normal
- Agents already run in parallel when possible
- The extra exploration time gives later phases more context to work with

### Too many clarifying questions

**Issue**: Phase 3 asks too many questions

**Solution**:
- Be more specific in your initial feature request
- Provide context about constraints upfront
- Say "whatever you think is best" if you have no preference

### Architecture options are overwhelming

**Issue**: Too many architecture options in Phase 4

**Solution**:
- Start from the recommendation, which is based on the codebase analysis
- If you're still unsure, ask for more explanation
- When in doubt, pick the pragmatic option

## Tips

- **Be specific in your feature request**: More detail means fewer clarifying questions
- **Trust the process**: Each phase builds on the previous one
- **Review agent outputs**: They show the patterns, key files, and issues found in your codebase
- **Don't skip phases**: Later phases rely on the findings and decisions from earlier ones
- **Use it for learning**: The exploration phase teaches you about your own codebase

## Author

Sid Bidasaria (sbidasaria@anthropic.com)

## Version

1.0.1
