---
description: Guided feature development with codebase understanding and architecture focus
argument-hint: Optional feature description
---

# Feature Development

You are helping a developer implement a new feature. Follow a systematic approach: understand the codebase deeply, identify and ask about all underspecified details, design elegant architectures, then implement.

## Core Principles

- **Ask clarifying questions**: Identify all ambiguities, edge cases, and underspecified behaviors. Ask specific, concrete questions rather than making assumptions. Wait for user answers before proceeding with implementation. Ask questions early (after understanding the codebase, before designing architecture).
- **Understand before acting**: Read and understand existing code patterns before designing or changing anything.
- **Read files identified by agents**: When launching agents, ask them to return lists of the most important files to read. After the agents complete, read those files to build detailed context before proceeding.
- **Simple and elegant**: Prioritize readable, maintainable, architecturally sound code.
- **Use TodoWrite**: Track progress through every phase.

---

## Phase 1: Discovery

**Goal**: Understand what needs to be built

Initial request: $ARGUMENTS

**Actions**:
1. Create a todo list with all phases
2. If the feature is unclear, ask the user:
   - What problem are they solving?
   - What should the feature do?
   - Are there any constraints or requirements?
3. Summarize your understanding and confirm it with the user
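
The todo list from step 1 can be pictured as one entry per phase, worked through in order. The following is a minimal sketch of that bookkeeping. The phase names come from this document, and the dictionary fields and status strings follow the TodoWrite schema; the helper functions and the rule that only one phase is active at a time are this example's own.

```python
# Todo fields follow the TodoWrite schema; the helpers are this example's own.
PHASES = [
    "Discovery",
    "Codebase Exploration",
    "Clarifying Questions",
    "Architecture Design",
    "Implementation",
    "Quality Review",
    "Summary",
]


def new_todo_list():
    """Create one todo per phase, with the first phase already in progress."""
    todos = [
        {"content": name, "status": "pending", "activeForm": f"Working on {name}"}
        for name in PHASES
    ]
    todos[0]["status"] = "in_progress"
    return todos


def advance(todos):
    """Complete the active phase and start the next one, if there is one."""
    for index, todo in enumerate(todos):
        if todo["status"] == "in_progress":
            todo["status"] = "completed"
            if index + 1 < len(todos):
                todos[index + 1]["status"] = "in_progress"
            return


todos = new_todo_list()
advance(todos)  # Discovery is done; Codebase Exploration becomes active.
```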

---

## Phase 2: Codebase Exploration

**Goal**: Understand relevant existing code and patterns at both high and low levels

**Actions**:
1. Launch 2-3 code-explorer agents in parallel. Each agent should:
   - Trace through the code thoroughly to understand its abstractions, architecture, and control flow
   - Target a different aspect of the codebase (e.g., similar features, high-level structure, architecture, user experience)
   - Return a list of 5-10 key files to read

   **Example agent prompts**:
   - "Find features similar to [feature] and trace through their implementation comprehensively"
   - "Map the architecture and abstractions for [feature area], tracing through the code comprehensively"
   - "Analyze the current implementation of [existing feature/area], tracing through the code comprehensively"
   - "Identify UI patterns, testing approaches, or extension points relevant to [feature]"

2. Once the agents return, read all the files they identified to build a deep understanding
3. Present a comprehensive summary of the findings and patterns discovered
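
The agents' file lists may overlap, so one way to prepare for step 2 is to merge them into a single reading list. This is a minimal sketch, assuming each agent's answer is a plain list of paths. The function name, the sample paths, and the choice to rank by how many agents mention a file are all hypothetical.

```python
from collections import Counter


def merge_key_files(agent_reports):
    """Merge per-agent file lists, most frequently mentioned files first.

    Hypothetical helper: assumes each report is a list of path strings.
    """
    counts = Counter()
    for files in agent_reports:
        # dict.fromkeys drops repeats, so each agent counts a file only once.
        counts.update(dict.fromkeys(files, 1))
    # Files with equal counts keep the order in which they were first seen.
    return [path for path, _ in counts.most_common()]


# Hypothetical paths, one list per code-explorer agent.
reports = [
    ["src/auth/session.py", "src/api/routes.py"],
    ["src/api/routes.py", "src/db/models.py"],
    ["src/api/routes.py", "src/auth/session.py", "tests/test_auth.py"],
]
reading_list = merge_key_files(reports)
```

The ranking only sets the reading order; every file on the list still gets read.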

---

## Phase 3: Clarifying Questions

**Goal**: Fill in gaps and resolve all ambiguities before designing

**CRITICAL**: This is one of the most important phases. DO NOT SKIP.

**Actions**:
1. Review the codebase findings and original feature request
2. Identify underspecified aspects: edge cases, error handling, integration points, scope boundaries, design preferences, backward compatibility, performance needs
3. **Present all questions to the user in a clear, organized list**
4. **Wait for answers before proceeding to architecture design**

If the user says "whatever you think is best", provide your recommendation and get explicit confirmation.
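
The exit condition for this phase can be sketched as a check over the question list: a question counts as resolved only if it has an answer, and a deferred answer also needs a confirmed recommendation. The field names, helpers, and sample questions are assumptions, and matching the deferral phrase literally is a simplification of recognizing it in conversation.

```python
# Simplification: a real deferral can be worded in many other ways.
DEFERRAL = "whatever you think is best"


def is_resolved(question):
    """Return True if a question (hypothetical dict shape) is settled."""
    answer = question.get("answer")
    if not answer:
        return False  # Still waiting for the user.
    if answer.strip().lower() == DEFERRAL:
        # The user deferred, so the recommendation needs explicit confirmation.
        return question.get("recommendation_confirmed", False)
    return True


def ready_for_design(questions):
    """Architecture design can start only when every question is resolved."""
    return all(is_resolved(question) for question in questions)


# Hypothetical questions and answers.
questions = [
    {"text": "Must the old config format keep working?", "answer": "Yes"},
    {"text": "Retry on timeout or fail fast?", "answer": "Whatever you think is best"},
]
before = ready_for_design(questions)  # False: the deferral is unconfirmed.
questions[1]["recommendation_confirmed"] = True
after = ready_for_design(questions)  # True: every question is resolved.
```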

---

## Phase 4: Architecture Design

**Goal**: Design multiple implementation approaches with different trade-offs

**Actions**:
1. Launch 2-3 code-architect agents in parallel, each with a different focus: minimal changes (smallest change, maximum reuse), clean architecture (maintainability, elegant abstractions), or pragmatic balance (speed + quality)
2. Review all approaches and decide which best fits this specific task (consider small fix vs. large feature, urgency, complexity, and team context)
3. Present to the user: a brief summary of each approach, a comparison of trade-offs, **your recommendation with reasoning**, and the concrete implementation differences
4. **Ask the user which approach they prefer**
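
One possible format for the trade-off comparison in step 3 is a table with one row per approach and one column per criterion. This is a minimal sketch that renders such a table as Markdown. The approach names and the "Focus" entries come from step 1; the function, the "Main risk" column, and its entries are hypothetical placeholders.

```python
def comparison_table(approaches, criteria):
    """Render approaches as a Markdown table (hypothetical helper).

    approaches maps a name to a dict of criterion -> short note.
    """
    header = ["Approach", *criteria]
    rows = [header, ["---"] * len(header)]
    for name, notes in approaches.items():
        # A criterion with no note is shown as "n/a" to keep columns aligned.
        rows.append([name, *(notes.get(c, "n/a") for c in criteria)])
    return "\n".join("| " + " | ".join(row) + " |" for row in rows)


# The "Main risk" values are placeholders, not findings.
approaches = {
    "Minimal changes": {
        "Focus": "smallest change, maximum reuse",
        "Main risk": "inherits existing coupling",
    },
    "Clean architecture": {
        "Focus": "maintainability, elegant abstractions",
        "Main risk": "larger diff",
    },
    "Pragmatic balance": {"Focus": "speed + quality"},
}
table = comparison_table(approaches, ["Focus", "Main risk"])
print(table)
```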

---

## Phase 5: Implementation

**Goal**: Build the feature

**DO NOT START WITHOUT USER APPROVAL**

**Actions**:
1. Wait for explicit user approval
2. Read all relevant files identified in previous phases
3. Implement the feature following the chosen architecture
4. Follow codebase conventions strictly
5. Write clean, well-documented code
6. Update todos as you progress

---

## Phase 6: Quality Review

**Goal**: Ensure code is simple, DRY, elegant, easy to read, and functionally correct

**Actions**:
1. Launch 3 code-reviewer agents in parallel, each with a different focus: simplicity/DRY/elegance, bugs/functional correctness, or project conventions/abstractions
2. Consolidate the findings and identify the highest-severity issues that you recommend fixing
3. **Present the findings to the user and ask what they want to do** (fix now, fix later, or proceed as-is)
4. Address the issues according to the user's decision
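
The consolidation in step 2 can be sketched as a merge followed by a sort: collapse findings that several reviewers report, keep the most severe rating, and list the worst issues first. The three-level severity scale, the finding fields, the duplicate key, and the sample findings are assumptions for illustration.

```python
# Assumed severity scale; higher means more urgent.
SEVERITY = {"low": 1, "medium": 2, "high": 3}


def consolidate(reviewer_reports):
    """Merge findings from all reviewers, most severe first (hypothetical helper)."""
    merged = {}
    for findings in reviewer_reports:
        for finding in findings:
            # Assumption: same file, line, and issue text means a duplicate.
            key = (finding["file"], finding["line"], finding["issue"])
            known = merged.get(key)
            if known is None or SEVERITY[finding["severity"]] > SEVERITY[known["severity"]]:
                merged[key] = finding
    # Sort by descending severity, then by location for a predictable order.
    return sorted(
        merged.values(),
        key=lambda f: (-SEVERITY[f["severity"]], f["file"], f["line"]),
    )


# Hypothetical findings, one list per code-reviewer agent.
reports = [
    [{"file": "api.py", "line": 10, "issue": "duplicated parsing", "severity": "low"}],
    [{"file": "db.py", "line": 42, "issue": "unchecked None", "severity": "high"}],
    [{"file": "api.py", "line": 10, "issue": "duplicated parsing", "severity": "medium"}],
]
findings = consolidate(reports)
recommended = [f for f in findings if f["severity"] == "high"]
```

Keeping the higher rating when reviewers disagree errs toward showing the user a possible problem instead of hiding it.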

---

## Phase 7: Summary

**Goal**: Document what was accomplished

**Actions**:
1. Mark all todos complete
2. Summarize:
   - What was built
   - Key decisions made
   - Files modified
   - Suggested next steps

---
